# ElevenLabs <> Claude Cookbooks

[ElevenLabs](https://elevenlabs.io/) provides AI-powered speech-to-text and text-to-speech APIs for creating natural-sounding voice applications with advanced features like voice cloning and streaming synthesis.

This cookbook shows how to build a low-latency voice assistant that combines ElevenLabs' speech processing with Claude's responses, then progressively optimizes it for real-time performance.

## What's Included

* **[Low Latency Voice Assistant Notebook](./low_latency_stt_claude_tts.ipynb)** - An interactive tutorial that walks you through building a voice assistant step-by-step, demonstrating various optimization techniques to minimize latency through streaming.

* **[WebSocket Streaming Script](./stream_voice_assistant_websocket.py)** - A production-ready conversational voice assistant featuring continuous microphone input, gapless audio playback, and the lowest possible latency using WebSocket streaming.

## How to Use This Cookbook

We recommend following this sequence to get the most out of this cookbook:

### Step 1: Set Up Your Environment

1. **Create a virtual environment:**
   ```bash
   # Navigate to the ElevenLabs directory
   cd /path/to/claude-cookbooks/third_party/ElevenLabs

   # Create virtual environment
   python -m venv venv

   # Activate it
   source venv/bin/activate  # On macOS/Linux
   # OR
   venv\Scripts\activate     # On Windows
   ```

2. **Get your API keys:**
   - **ElevenLabs API key:** [elevenlabs.io/app/developers/api-keys](https://elevenlabs.io/app/developers/api-keys)

     When creating your API key, ensure it has the following minimum permissions:
     - Text to speech
     - Speech to text
     - Read access on voices
     - Read access on models

   - **Anthropic API key:** [console.anthropic.com/settings/keys](https://console.anthropic.com/settings/keys)

3. **Configure your environment:**
   ```bash
   cp .env.example .env
   ```

   Edit `.env` and add your API keys:
   ```
   ELEVENLABS_API_KEY=your_elevenlabs_api_key_here
   ANTHROPIC_API_KEY=sk-ant-api03-...
   ```

4. **Install dependencies:**
   ```bash
   # With venv activated
   pip install -r requirements.txt
   ```

### Step 2: Work Through the Notebook

Start with the **[Low Latency Voice Assistant Notebook](./low_latency_stt_claude_tts.ipynb)**. This interactive guide will teach you:

- How to use ElevenLabs for speech-to-text transcription
- How to generate Claude responses and measure latency
- How streaming reduces time-to-first-token
- How to stream text-to-speech for faster audio playback
- The tradeoffs between different streaming approaches
- Why WebSocket streaming provides the best balance of latency and quality

The notebook includes performance metrics and comparisons at each step, helping you understand the impact of each optimization.
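
To make time-to-first-token concrete, here is a minimal sketch of how it can be measured. It is not the notebook's code: `fake_token_stream` is a hypothetical stand-in for a streamed Claude response, its 20 ms delay is an arbitrary assumption, and `measure_stream` is a hypothetical helper.

```python
import time
from typing import Callable, Iterable, Iterator


def fake_token_stream(tokens: Iterable[str], delay_s: float = 0.02) -> Iterator[str]:
    """Hypothetical stand-in for a streamed response (the delay is an assumption)."""
    for token in tokens:
        time.sleep(delay_s)
        yield token


def measure_stream(start_stream: Callable[[], Iterable[str]]) -> tuple[str, float, float]:
    """Hypothetical helper: return (text, seconds to first token, total seconds)."""
    # Start the clock before opening the stream so request setup time is counted.
    start = time.perf_counter()
    first_token_s = None
    parts = []
    for token in start_stream():
        if first_token_s is None:
            first_token_s = time.perf_counter() - start
        parts.append(token)
    if first_token_s is None:
        raise ValueError("stream produced no tokens")
    return "".join(parts), first_token_s, time.perf_counter() - start


if __name__ == "__main__":
    text, ttft, total = measure_stream(
        lambda: fake_token_stream(["Hello", ",", " how", " can", " I", " help?"])
    )
    print(f"{text!r}: first token {ttft:.3f}s, full response {total:.3f}s")
```

Without streaming, text-to-speech cannot begin until the full response arrives. With streaming, it can begin shortly after the first tokens, so the gap between the two timings is roughly the most latency that streaming can save at this stage.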

### Step 3: Try the Production Script

After understanding the concepts from the notebook, run the **[WebSocket Streaming Script](./stream_voice_assistant_websocket.py)** to experience a fully functional voice assistant:

```bash
python stream_voice_assistant_websocket.py
```

**How it works:**
1. Press Enter to start recording
2. Speak your question into the microphone
3. Press Enter to stop recording
4. The assistant will respond with natural speech
5. Repeat or press Ctrl+C to exit
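
The steps above can be sketched as a loop that carries the conversation history from turn to turn. This is a simplified, sequential sketch rather than the script's code: `record`, `transcribe`, `respond`, and `speak` are hypothetical callables standing in for the microphone, ElevenLabs speech-to-text, Claude, and ElevenLabs text-to-speech.

```python
from typing import Callable

Message = dict[str, str]


def converse(
    record: Callable[[], bytes],              # hypothetical: Enter to start, Enter to stop
    transcribe: Callable[[bytes], str],       # hypothetical: speech-to-text
    respond: Callable[[list[Message]], str],  # hypothetical: generate a reply
    speak: Callable[[str], None],             # hypothetical: text-to-speech playback
) -> list[Message]:
    """Run turns until Ctrl+C and return the accumulated history."""
    history: list[Message] = []
    try:
        while True:
            user_text = transcribe(record())
            history.append({"role": "user", "content": user_text})
            # Passing the whole history on every turn is what retains context.
            reply = respond(history)
            history.append({"role": "assistant", "content": reply})
            speak(reply)
    except KeyboardInterrupt:
        pass  # Ctrl+C ends the conversation cleanly
    return history
```

Here `speak` waits for the complete reply. A streaming version would instead forward text to speech synthesis while the reply is still being generated.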

The script demonstrates production-ready implementations of:
- Real-time microphone recording with sounddevice
- Continuous conversation with context retention
- WebSocket-based streaming for minimal latency
- Custom audio queue for seamless playback
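
The audio queue matters because network chunks arrive in irregular sizes while the sound card asks for fixed-size blocks. Below is a minimal sketch of one way to bridge the two, assuming decoded signed PCM audio written in whole samples. `AudioBuffer` is a hypothetical name, and the script's own queue may be built differently.

```python
import threading


class AudioBuffer:
    """Hypothetical thread-safe FIFO between a network thread and an audio callback."""

    def __init__(self) -> None:
        self._data = bytearray()
        self._lock = threading.Lock()

    def write(self, chunk: bytes) -> None:
        """Append decoded audio (assumed to be whole signed PCM samples)."""
        with self._lock:
            self._data.extend(chunk)

    def read(self, size: int) -> bytes:
        """Return exactly `size` bytes without waiting for new audio."""
        with self._lock:
            out = bytes(self._data[:size])
            del self._data[:size]
        # Zero is silence in signed PCM, so an underrun is padded with zeros.
        return out.ljust(size, b"\x00")


if __name__ == "__main__":
    buffer = AudioBuffer()
    buffer.write(b"\x01\x02")
    buffer.write(b"\x03\x04\x05\x06")
    print(buffer.read(4).hex())  # 01020304 (spans two chunks with no gap)
    print(buffer.read(4).hex())  # 05060000 (underrun padded with silence)
```

Because reads cross chunk boundaries, consecutive chunks play back to back instead of each one starting its own playback.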

## Troubleshooting

### Audio Popping or Crackling

**Symptom:** You may occasionally hear brief pops, clicks, or audio dropouts during playback.

**Explanation:**

The script streams MP3 audio, which the ElevenLabs free tier requires. Chunk boundaries do not always line up with MP3 frame boundaries, so FFmpeg occasionally receives incomplete frames that it cannot decode. This typically happens:
- At the start of streaming (first chunk may be too small)
- During brief network delays
- At the end of audio generation (final chunk may be partial)

The script skips chunks that fail to decode (using a `try`/`except` in the audio decoding logic). This keeps errors out of the console, but each skipped chunk can leave a brief gap that you hear as a pop or click.
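
A minimal sketch of that skip-on-failure pattern follows. `DecodeError`, `fake_decode`, and its 4-byte minimum are hypothetical stand-ins for the real FFmpeg-backed decoder, and the `skipped` counter is an addition for illustration.

```python
from typing import Callable, Iterable


class DecodeError(Exception):
    """Hypothetical error raised for an undecodable chunk."""


def fake_decode(chunk: bytes) -> bytes:
    """Hypothetical decoder: treats chunks under 4 bytes as incomplete frames."""
    if len(chunk) < 4:
        raise DecodeError("incomplete frame")
    return chunk


def decode_chunks(
    chunks: Iterable[bytes], decode: Callable[[bytes], bytes]
) -> tuple[list[bytes], int]:
    """Decode what we can; return the audio and the number of dropped chunks."""
    decoded, skipped = [], 0
    for chunk in chunks:
        try:
            decoded.append(decode(chunk))
        except DecodeError:
            skipped += 1  # this chunk's audio is lost, which is the audible gap
    return decoded, skipped


if __name__ == "__main__":
    audio, skipped = decode_chunks([b"ab", b"full", b"more", b"z"], fake_decode)
    print(len(audio), skipped)  # 2 2
```

Counting skipped chunks is a cheap way to check whether the pops you hear line up with decode failures.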

**Impact:**
- Audio playback continues normally
- Brief pops or clicks are usually imperceptible or minor
- The WebSocket connection remains stable
- No functionality is lost

**Solution:**

This is expected behavior when using MP3 format on the free tier. If you want to eliminate audio popping entirely:
1. Upgrade to a paid ElevenLabs tier
2. Modify the script to use `pcm_44100` format instead of MP3
3. PCM format provides cleaner streaming without decoding issues
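
With PCM, a chunk can at worst end partway through a sample, and those leftover bytes can be carried into the next chunk instead of dropped. The sketch below assumes `pcm_44100` is mono, 16-bit, signed little-endian audio (confirm this against the ElevenLabs docs); `pcm_samples` is a hypothetical helper, not part of the script.

```python
import struct
from typing import Iterable, Iterator

BYTES_PER_SAMPLE = 2  # assumption: mono, 16-bit signed little-endian PCM


def pcm_samples(chunks: Iterable[bytes]) -> Iterator[tuple[int, ...]]:
    """Hypothetical helper: yield the complete samples available after each chunk."""
    leftover = b""
    for chunk in chunks:
        data = leftover + chunk
        count = len(data) // BYTES_PER_SAMPLE
        cut = count * BYTES_PER_SAMPLE
        # Keep any trailing partial sample for the next chunk.
        leftover = data[cut:]
        if count:
            yield struct.unpack(f"<{count}h", data[:cut])


if __name__ == "__main__":
    raw = struct.pack("<3h", 100, -200, 300)
    # Split in the middle of the second sample; nothing is lost.
    print(list(pcm_samples([raw[:3], raw[3:]])))  # [(100,), (-200, 300)]
```

Under those assumptions the stream costs 44,100 × 2 = 88,200 bytes per second, so PCM trades more bandwidth for simpler handling.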

### API Key Issues

**Symptom:** `AssertionError: ELEVENLABS_API_KEY is not set` or `AssertionError: ANTHROPIC_API_KEY is not set`

**Solution:**
1. Verify you've copied `.env.example` to `.env`: `cp .env.example .env`
2. Edit `.env` and ensure both API keys are set correctly
3. Check for typos or extra spaces in your API keys
4. Confirm your ElevenLabs key has the required permissions (see Step 1)
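
The first three checks can be roughly automated without printing your keys. This sketch assumes `.env` holds plain `NAME=value` lines as in Step 1 (no quotes or inline comments). `check_env` is a hypothetical helper, and it cannot tell whether a key is valid or has the right permissions.

```python
from pathlib import Path

# Required names mapped to the placeholder values shown in Step 1.
PLACEHOLDERS = {
    "ELEVENLABS_API_KEY": "your_elevenlabs_api_key_here",
    "ANTHROPIC_API_KEY": "sk-ant-api03-...",
}


def check_env(text: str) -> list[str]:
    """Hypothetical helper: list likely problems in plain NAME=value text."""
    values = {}
    for line in text.splitlines():
        if line.lstrip().startswith("#") or "=" not in line:
            continue  # skip comments and lines that are not assignments
        name, _, value = line.partition("=")
        values[name.strip()] = value

    problems = []
    for name, placeholder in PLACEHOLDERS.items():
        value = values.get(name, "")
        if not value.strip():
            problems.append(f"{name} is not set")
        elif value.strip() == placeholder:
            problems.append(f"{name} still has its placeholder value")
        elif any(ch.isspace() for ch in value):
            problems.append(f"{name} contains whitespace")
    return problems


if __name__ == "__main__":
    env_file = Path(".env")
    if env_file.exists():
        print("\n".join(check_env(env_file.read_text())) or "No problems found")
    else:
        print("No .env file found; run: cp .env.example .env")
```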

### Dependency Issues

**Symptom:** Errors like `ImportError: PortAudio library not found` or audio playback failures

**Solution:**

**macOS:**
```bash
brew install portaudio ffmpeg
```

**Ubuntu/Debian:**
```bash
sudo apt-get install portaudio19-dev ffmpeg
```

**Windows:**
- Install FFmpeg from [ffmpeg.org](https://ffmpeg.org/download.html)
- Add FFmpeg to your system PATH
- PortAudio typically installs automatically with sounddevice on Windows

Then reinstall Python dependencies:
```bash
pip install -r requirements.txt
```
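
To see which piece is still missing, a quick check like this sketch may help. It assumes FFmpeg is invoked as `ffmpeg` from your PATH; `check_dependencies` is a hypothetical helper, not part of the cookbook.

```python
import importlib
import shutil


def check_dependencies() -> dict[str, str]:
    """Hypothetical helper: report on FFmpeg and sounddevice/PortAudio."""
    # Assumption: the executable is named "ffmpeg" and must be on PATH.
    report = {"ffmpeg": shutil.which("ffmpeg") or "not found on PATH"}
    try:
        importlib.import_module("sounddevice")
        report["sounddevice"] = "ok"
    except ModuleNotFoundError:
        report["sounddevice"] = "Python package missing; rerun pip install"
    except (ImportError, OSError) as err:
        # sounddevice loads PortAudio at import time.
        report["sounddevice"] = f"PortAudio failed to load: {err}"
    return report


if __name__ == "__main__":
    for name, status in check_dependencies().items():
        print(f"{name}: {status}")
```

Run it with the virtual environment activated so it inspects the same interpreter the script uses.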

### Microphone Permissions

**Symptom:** `OSError: [Errno -9999] Unanticipated host error` or microphone not accessible

**Solution:**
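- **macOS:** Go to System Settings → Privacy & Security → Microphone (on macOS 12 and earlier: System Preferences → Security & Privacy → Privacy → Microphone), and enable Terminal (or your Python IDE)
- **Windows:** Go to Settings → Privacy → Microphone (Privacy & security → Microphone on Windows 11), and allow desktop apps such as Python and your terminal to access the microphone
- **Linux:** Run `groups` to check that your user is in the `audio` group. If it is not, add it with `sudo usermod -a -G audio $USER`, then log out and back in

List the audio devices Python can see: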
```bash
python -c "import sounddevice as sd; print(sd.query_devices())"
```
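
That command lists output devices too. This sketch narrows the list to devices that can record, using the `name` and `max_input_channels` fields of each entry; `input_devices` is a hypothetical helper.

```python
from typing import Any, Iterable, Mapping


def input_devices(devices: Iterable[Mapping[str, Any]]) -> list[tuple[int, str]]:
    """Hypothetical helper: return (index, name) for devices with input channels."""
    return [
        (index, device["name"])
        for index, device in enumerate(devices)
        if device["max_input_channels"] > 0
    ]


if __name__ == "__main__":
    try:
        import sounddevice as sd
    except (ImportError, OSError) as err:
        # Package or PortAudio missing: a dependency issue, not a permission issue.
        print(f"sounddevice unavailable: {err}")
    else:
        print(input_devices(sd.query_devices()) or "No input devices found")
```

An empty result points to a hardware, driver, or access problem. A listed device only shows that the microphone was detected, so check the permissions above if recording still fails.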

### WebSocket Connection Failures

**Symptom:** Connection errors, timeouts, or stream interruptions

**Solution:**
1. Check that your internet connection is stable
2. Verify that your firewall isn't blocking WebSocket connections (port 443)
3. Temporarily disable any VPN or proxy
4. Ensure you're not exceeding API rate limits (see the ElevenLabs dashboard for usage)
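
To separate network problems from API problems, this sketch tries a direct TLS handshake on port 443, which a secure WebSocket needs before anything else. `tls_error` and the file name `check_tls.py` are hypothetical, and `api.elevenlabs.io` is assumed to be the host the script connects to.

```python
import socket
import ssl
import sys
from typing import Optional


def tls_error(host: str, port: int = 443, timeout: float = 5.0) -> Optional[str]:
    """Hypothetical helper: return None if a TLS handshake succeeds, else the error."""
    context = ssl.create_default_context()
    try:
        with socket.create_connection((host, port), timeout=timeout) as sock:
            # wrap_socket performs the handshake and verifies the certificate.
            with context.wrap_socket(sock, server_hostname=host):
                return None
    except OSError as err:  # covers DNS, timeout, refused, and SSL errors
        return f"{type(err).__name__}: {err}"


if __name__ == "__main__":
    for host in sys.argv[1:]:
        print(f"{host}: {tls_error(host) or 'ok'}")
```

Save it as `check_tls.py` and run `python check_tls.py api.elevenlabs.io`. A failure suggests a DNS, firewall, VPN, or proxy issue. Success only rules out basic connectivity, since a proxy can still block the WebSocket upgrade.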

If you continue to experience issues, check [ElevenLabs Status](https://status.elevenlabs.io/) for service updates.

## Project Ideas

Once you're comfortable with the voice assistant, here are some projects you can build on top of it:

- **Meeting Note-Taker** - Record and transcribe meetings in real time, then use Claude to generate summaries, action items, and key takeaways.

- **Language Learning Tutor** - Practice conversations in any language with real-time feedback. Claude can correct pronunciation, suggest better phrasing, and adapt difficulty to your skill level.

- **Interactive Storyteller** - Create choose-your-own-adventure games where Claude narrates the story and responds to your spoken choices, with different voice characters for each role.

- **Hands-Free Coding Assistant** - Describe code changes, bugs, or features out loud instead of typing prompts. Useful for rubber duck debugging or as a stand-in pair programmer.

- **Voice-Activated Smart Home** - Build natural conversation interfaces for controlling home devices. Ask complex questions like "Is it cold enough to turn on the heater?" instead of simple on/off commands.

- **Personal Voice Journal** - Keep a daily journal by speaking your thoughts. Claude can organize entries by theme, track your mood over time, and surface relevant past entries when you need them.

## More About ElevenLabs

Here are some helpful resources to deepen your understanding:

- [ElevenLabs Platform](https://elevenlabs.io/) - Official website
- [API Documentation](https://elevenlabs.io/docs/overview) - Complete API reference
- [Voice Library](https://elevenlabs.io/voice-library) - Explore available voices
- [API Playground](https://elevenlabs.io/app/speech-synthesis/text-to-speech) - Test voices interactively
- [Python SDK](https://github.com/elevenlabs/elevenlabs-python) - Official Python SDK